# httpx_aiohttp (vendored)

This directory contains a vendored copy of **httpx-aiohttp**, which provides the
aiohttp-backed transport behind this SDK's `DefaultAioHttpClient`.

- **Library:** httpx-aiohttp (<https://github.com/karpetrosyan/httpx-aiohttp>)
- **Version:** 0.2.0
- **Copyright:** © 2025, Karen Petrosyan
- **License:** BSD-3-Clause (full text in `LICENSE` in this directory)
- **Source:** the `httpx2` variant only, namely `src/httpx_aiohttp/httpx2/{__init__,client,transport}.py`
  from the published `httpx_aiohttp-0.2.0.tar.gz` sdist
  (sha256 `d4796b981f04734f1d1db9b4d9326ea16bc994f126460b93b69036262cd4a9d8`).
  The upstream package's httpx-1.x variant is not vendored.
- **Integrity:** below the header added at the top of each file, the vendored
  `__init__.py` and `client.py` are byte-identical to their sdist counterparts,
  and `transport.py` differs only as listed under Modifications. The files in
  the sdist have these hashes and sizes:
  - `__init__.py`: sha256 `f1925ca049c372847b66b7842408ba7dd603751ccf07a3af97cc19e1f4a72aa5` (305 bytes)
  - `client.py`: sha256 `c7f6cb750732322ef8bbc18ae129d74076e45b0245ebfb09ce2425d2b1461fa8` (1,805 bytes)
  - `transport.py`: sha256 `d87ff5540bd66964700e29c1e69ca0c0cdef9780facf530c17050f22d564f93c` (7,109 bytes)
- **Modifications:** Anthropic PBC added a provenance header to each file in 2026.
  It also changed one entry of `AIOHTTP_EXC_MAP` in `transport.py` and added
  another, so that a connection that fails without timing out is not reported as
  a timeout:
  - `aiohttp.ClientConnectionError` maps to `httpx.ConnectError` (upstream:
    `httpx.ConnectTimeout`).
  - `aiohttp.ConnectionTimeoutError` maps to `httpx.ConnectTimeout` (upstream has no
    entry), so that a connect timeout keeps the type upstream gives it.

The code is vendored rather than depended on so the `aiohttp` extra resolves from
any package index. It is excluded from this SDK's own linting and type-checking
(see the `_vendor` entries in `pyproject.toml`) so it stays easy to compare with
upstream. To update, re-copy from upstream and re-apply any modification above
that upstream still lacks. Record any other edit under Modifications.
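
The comparison with upstream can be scripted from the values under Source and
Integrity. A minimal sketch, assuming the sdist unpacks to a top-level
`httpx_aiohttp-0.2.0/` directory and the vendored files sit directly in this
directory; the function names are hypothetical and not part of this SDK.

```python
import difflib
import hashlib
import tarfile
from pathlib import Path
from typing import Dict, List

SDIST_SHA256 = "d4796b981f04734f1d1db9b4d9326ea16bc994f126460b93b69036262cd4a9d8"
EXPECTED = {  # file name -> (sha256, size in bytes)
    "__init__.py": ("f1925ca049c372847b66b7842408ba7dd603751ccf07a3af97cc19e1f4a72aa5", 305),
    "client.py": ("c7f6cb750732322ef8bbc18ae129d74076e45b0245ebfb09ce2425d2b1461fa8", 1805),
    "transport.py": ("d87ff5540bd66964700e29c1e69ca0c0cdef9780facf530c17050f22d564f93c", 7109),
}
# Assumption: the name of the top-level directory inside the sdist.
PREFIX = "httpx_aiohttp-0.2.0/src/httpx_aiohttp/httpx2/"


def sha256(data: bytes) -> str:
    return hashlib.sha256(data).hexdigest()


def read_upstream(sdist: Path) -> Dict[str, bytes]:
    """Hypothetical helper: verify the sdist, then return the three upstream files."""
    if sha256(sdist.read_bytes()) != SDIST_SHA256:
        raise ValueError("sdist hash mismatch")
    files = {}
    with tarfile.open(sdist, "r:gz") as tar:
        for name, expected in EXPECTED.items():
            member = tar.extractfile(PREFIX + name)
            if member is None:
                raise ValueError(f"{name} is not a regular file")
            data = member.read()
            if (sha256(data), len(data)) != expected:
                raise ValueError(f"{name} hash or size mismatch")
            files[name] = data
    return files


def diff_vendored(upstream: bytes, vendored: bytes) -> List[str]:
    """Hypothetical helper: empty when vendored is a prefix plus the upstream bytes."""
    if vendored.endswith(upstream):
        return []
    return list(
        difflib.unified_diff(
            upstream.decode().splitlines(),
            vendored.decode().splitlines(),
            "upstream",
            "vendored",
            lineterm="",
        )
    )


def check(sdist: Path, vendor_dir: Path) -> None:
    """Hypothetical entry point: print one result per vendored file."""
    for name, data in read_upstream(sdist).items():
        # Assumption: the vendored file has the same name, directly in vendor_dir.
        diff = diff_vendored(data, (vendor_dir / name).read_bytes())
        print(name, "matches below the header" if not diff else "\n" + "\n".join(diff))
```

Called as `check(Path("httpx_aiohttp-0.2.0.tar.gz"), Path("."))` from this
directory, it should report a match for `__init__.py` and `client.py`, and a diff
for `transport.py` limited to the header and the `AIOHTTP_EXC_MAP` entries. The
suffix test does not inspect the header itself, so that part still needs review
by eye.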

Attribution here records provenance only. Nothing in this SDK is endorsed or
promoted by the authors of httpx-aiohttp.
