# Anthropic Foundry

To use this library with Foundry, instantiate the `AnthropicFoundry` class (or `AsyncAnthropicFoundry` for async code) instead of the `Anthropic` class.

## Installation

```bash
pip install anthropic
```

## Usage

### Basic Usage with API Key

```python
from anthropic import AnthropicFoundry

client = AnthropicFoundry(
    api_key="...",  # defaults to ANTHROPIC_FOUNDRY_API_KEY environment variable
    resource="my-resource",  # your Foundry resource
)

message = client.messages.create(
    model="claude-sonnet-5-6",
    max_tokens=1024,
    messages=[{"role": "user", "content": "Hello!"}],
)

# The response content is a list of typed blocks; print only the text blocks.
for block in message.content:
    if block.type == "text":
        print(block.text)
```
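
If you need the reply as a single string rather than printed output, the same block filtering can be wrapped in a small helper. This is a minimal sketch: `extract_text` is a hypothetical name, not part of the library, and `fake_message` is a stand-in that mimics only the `content`, `type`, and `text` attributes so the example runs without credentials.

```python
from types import SimpleNamespace


def extract_text(message) -> str:
    """Hypothetical helper: join all text blocks, skipping other block types."""
    return "".join(block.text for block in message.content if block.type == "text")


# Assumption: a stand-in for the object returned by client.messages.create().
fake_message = SimpleNamespace(
    content=[
        SimpleNamespace(type="text", text="Hello"),
        SimpleNamespace(type="tool_use"),  # no `text` attribute, so it must be skipped
        SimpleNamespace(type="text", text=" there!"),
    ]
)

reply = extract_text(fake_message)
print(reply)  # Hello there!
```

Checking `block.type` first matters because not every block type has a `text` attribute. With a real client, pass the response directly: `extract_text(message)`.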

### Using Azure AD Token Provider

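To avoid storing a long-lived API key, you can authenticate with Azure AD (Microsoft Entra ID) instead. This example builds a token provider with the `azure-identity` package, which is installed separately (`pip install azure-identity`):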

```python
from anthropic import AnthropicFoundry
from azure.identity import DefaultAzureCredential
from azure.identity import get_bearer_token_provider

credential = DefaultAzureCredential()
token_provider = get_bearer_token_provider(
    credential, 
    "https://ai.azure.com/.default"
)

client = AnthropicFoundry(
    azure_ad_token_provider=token_provider,
    resource="my-resource",
)

message = client.messages.create(
    model="claude-sonnet-5-6",
    max_tokens=1024,
    messages=[{"role": "user", "content": "Hello!"}],
)

for block in message.content:
    if block.type == "text":
        print(block.text)
```
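
An application that supports both authentication methods can pick one at startup. The sketch below assumes one possible policy (use an API key when `ANTHROPIC_FOUNDRY_API_KEY` is set, otherwise fall back to Azure AD); that policy and the `foundry_auth_kwargs` helper are hypothetical and not part of the library.

```python
import os
from typing import Any, Dict, Mapping


def foundry_auth_kwargs(env: Mapping[str, str] = os.environ) -> Dict[str, Any]:
    """Hypothetical helper: return keyword arguments for exactly one auth method."""
    # Assumed policy: prefer the API key when one is configured.
    api_key = env.get("ANTHROPIC_FOUNDRY_API_KEY")
    if api_key:
        return {"api_key": api_key}

    # Imported here so azure-identity is only required on the Azure AD path.
    from azure.identity import DefaultAzureCredential, get_bearer_token_provider

    token_provider = get_bearer_token_provider(
        DefaultAzureCredential(),
        "https://ai.azure.com/.default",
    )
    return {"azure_ad_token_provider": token_provider}


# Demo with a placeholder environment instead of os.environ.
auth_kwargs = foundry_auth_kwargs({"ANTHROPIC_FOUNDRY_API_KEY": "placeholder-key"})
print(list(auth_kwargs))  # ['api_key']
```

The result can be unpacked into the constructor: `AnthropicFoundry(resource="my-resource", **foundry_auth_kwargs())`.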

## Examples

### Streaming Messages

```python
from anthropic import AnthropicFoundry

client = AnthropicFoundry(
    api_key="...",
    resource="my-resource",
)

with client.messages.stream(
    model="claude-sonnet-5-6",
    max_tokens=1024,
    messages=[{"role": "user", "content": "Write a haiku about programming"}],
) as stream:
    # text_stream yields text fragments as they arrive; flush to show them immediately.
    for text in stream.text_stream:
        print(text, end="", flush=True)
```
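
To display text as it streams and also keep the full reply, you can collect the fragments while printing them. This minimal sketch uses a hypothetical `print_and_collect` helper, and a plain list of made-up strings stands in for `stream.text_stream`.

```python
from typing import Iterable, List


def print_and_collect(text_stream: Iterable[str]) -> str:
    """Hypothetical helper: print each fragment, then return the joined text."""
    parts: List[str] = []
    for text in text_stream:
        print(text, end="", flush=True)
        parts.append(text)
    print()  # end the output line once the stream is exhausted
    return "".join(parts)


# Assumption: placeholder fragments standing in for stream.text_stream.
full_text = print_and_collect(["Bugs ", "hide ", "in ", "the ", "code"])
```

With a real client, call `print_and_collect(stream.text_stream)` inside the `with` block, while the stream is still open.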

### Async Usage

```python
import asyncio

from anthropic import AsyncAnthropicFoundry


async def main():
    client = AsyncAnthropicFoundry(
        api_key="...",
        resource="my-resource",
    )

    message = await client.messages.create(
        model="claude-sonnet-5-6",
        max_tokens=1024,
        messages=[{"role": "user", "content": "Hello!"}],
    )

    for block in message.content:
        if block.type == "text":
            print(block.text)


asyncio.run(main())
```
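
The async client is most useful when several requests are in flight at once. The sketch below sends prompts concurrently with `asyncio.gather`; `ask` and `ask_all` are hypothetical helpers, and `fake_client` is a stand-in that echoes the prompt so the example runs offline.

```python
import asyncio
from types import SimpleNamespace
from typing import List


async def ask(client, prompt: str) -> str:
    """Hypothetical helper: send one prompt and return the text of the reply."""
    message = await client.messages.create(
        model="claude-sonnet-5-6",
        max_tokens=1024,
        messages=[{"role": "user", "content": prompt}],
    )
    return "".join(block.text for block in message.content if block.type == "text")


async def ask_all(client, prompts: List[str]) -> List[str]:
    """Hypothetical helper: run all prompts concurrently on one shared client."""
    # gather returns results in the order of its arguments, not completion order.
    return await asyncio.gather(*(ask(client, prompt) for prompt in prompts))


async def fake_create(**kwargs):
    # Assumption: mimics only the response attributes that `ask` reads.
    prompt = kwargs["messages"][0]["content"]
    await asyncio.sleep(0)  # yield control, as a network call would
    return SimpleNamespace(content=[SimpleNamespace(type="text", text=f"echo: {prompt}")])


fake_client = SimpleNamespace(messages=SimpleNamespace(create=fake_create))
replies = asyncio.run(ask_all(fake_client, ["Hello!", "Goodbye!"]))
print(replies)  # ['echo: Hello!', 'echo: Goodbye!']
```

To send real requests, pass an `AsyncAnthropicFoundry` instance in place of `fake_client`. For long prompt lists, an `asyncio.Semaphore` can cap how many requests run at the same time.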

### Async Streaming

```python
import asyncio

from anthropic import AsyncAnthropicFoundry


async def main():
    client = AsyncAnthropicFoundry(
        api_key="...",
        resource="my-resource",
    )

    async with client.messages.stream(
        model="claude-sonnet-5-6",
        max_tokens=1024,
        messages=[{"role": "user", "content": "Write a haiku about programming"}],
    ) as stream:
        async for text in stream.text_stream:
            print(text, end="", flush=True)


asyncio.run(main())
```
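
To hand streamed text to another part of your application instead of printing it, the stream can be wrapped in an async generator. This is a sketch under stated assumptions: `stream_reply` is a hypothetical helper, and `fake_client` is a stand-in that yields made-up fragments through the same `async with` and `text_stream` pattern.

```python
import asyncio
from contextlib import asynccontextmanager
from types import SimpleNamespace
from typing import AsyncIterator, List


async def stream_reply(client, prompt: str) -> AsyncIterator[str]:
    """Hypothetical helper: yield reply fragments as they arrive."""
    async with client.messages.stream(
        model="claude-sonnet-5-6",
        max_tokens=1024,
        messages=[{"role": "user", "content": prompt}],
    ) as stream:
        async for text in stream.text_stream:
            yield text


async def fake_fragments() -> AsyncIterator[str]:
    # Assumption: placeholder fragments standing in for model output.
    for fragment in ("Silent ", "keys ", "click"):
        yield fragment


@asynccontextmanager
async def fake_stream(**kwargs):
    # Assumption: mimics only the text_stream attribute; arguments are ignored.
    yield SimpleNamespace(text_stream=fake_fragments())


async def collect(client) -> List[str]:
    """Hypothetical consumer: gather every fragment into a list."""
    return [text async for text in stream_reply(client, "Write a haiku about programming")]


fake_client = SimpleNamespace(messages=SimpleNamespace(stream=fake_stream))
fragments = asyncio.run(collect(fake_client))
print(fragments)  # ['Silent ', 'keys ', 'click']
```

If a consumer stops iterating early, call `aclose()` on the generator so the `async with` block exits promptly.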