# Claude Models on Google Cloud (Anthropic managed)

`AnthropicGoogleCloud` is a client for the full Anthropic API — Messages, Models,
Batches, Files, Admin, and every beta surface — served through Google Cloud. You
authenticate with Google Cloud IAM credentials, billing flows through Google
Cloud Marketplace, and model strings are the same first-party identifiers used
with the `Anthropic` client.

This client never reads `ANTHROPIC_API_KEY`, `ANTHROPIC_AUTH_TOKEN`, or
`ANTHROPIC_BASE_URL`; it authenticates with Google credentials only.

## Installation

Google auth support is an optional dependency:

```bash
pip install "anthropic[google_cloud]"
```

## Authentication

Precedence (first match wins, unless `skip_auth=True`):

1. `token_provider` — a callable returning a GCP access token, invoked on every
   request (so it can refresh internally). On the async client it may be async or
   return an awaitable; sync providers are run off the event loop.
2. `credentials` — a `google.auth` Credentials object, refreshed as needed.
3. Application Default Credentials — discovered via `google.auth.default()`,
   loaded lazily on the first request and cached for the life of the client. ADC
   covers `gcloud auth application-default login`, `GOOGLE_APPLICATION_CREDENTIALS`,
   workload identity on GKE/Cloud Run, and the GCE/Cloud Functions metadata server.
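
The precedence order can be sketched as a plain function. This is a minimal
illustration, not the SDK's implementation: `select_auth_mode`, its return
labels, and the error it raises belong to this sketch.

```python
from typing import Any, Callable, Optional


def select_auth_mode(
    *,
    token_provider: Optional[Callable[[], Any]] = None,
    credentials: Optional[Any] = None,
    skip_auth: bool = False,
) -> str:
    """Hypothetical helper: report which credential source would be used."""
    if skip_auth:
        # skip_auth cannot be combined with a credential argument.
        if token_provider is not None or credentials is not None:
            raise ValueError("skip_auth excludes token_provider and credentials")
        return "none"
    if token_provider is not None:
        return "token_provider"
    if credentials is not None:
        return "credentials"
    # Nothing explicit was passed, so fall back to Application Default Credentials.
    return "adc"


print(select_auth_mode(token_provider=lambda: "token", credentials=object()))  # token_provider
print(select_auth_mode())  # adc
```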

When the base URL is derived (that is, neither `base_url` nor
`ANTHROPIC_GOOGLE_CLOUD_BASE_URL` is set), a `workspace_id` is required for every
route outside `/v1/organizations`, `/v1/user_profiles`, and `/v1/compliance`.
Those organization-level routes are sent to the project's organization endpoint
and do not need a workspace. `skip_auth=True` cannot be combined with
`token_provider` or `credentials`.
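
A minimal sketch of the workspace rule, useful for checking which calls need a
`workspace_id`. The helper name is hypothetical.

```python
ORG_LEVEL_PREFIXES = ("/v1/organizations", "/v1/user_profiles", "/v1/compliance")


def needs_workspace_id(path: str, *, base_url_derived: bool = True) -> bool:
    """Hypothetical helper: does a request to `path` require a workspace_id?"""
    if not base_url_derived:
        # The requirement only applies when the client derives the URL itself.
        return False
    is_org_level = any(
        path == prefix or path.startswith(prefix + "/") for prefix in ORG_LEVEL_PREFIXES
    )
    return not is_org_level


print(needs_workspace_id("/v1/messages"))  # True
print(needs_workspace_id("/v1/organizations"))  # False
```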

## Usage

### Application Default Credentials (recommended)

For local development, run `gcloud auth application-default login` first, then:

```python
from anthropic import AnthropicGoogleCloud

client = AnthropicGoogleCloud(
    project="your-gcp-project",  # or ANTHROPIC_GOOGLE_CLOUD_PROJECT
    location="us-central1",
    workspace_id="wrkspc_...",  # or ANTHROPIC_GOOGLE_CLOUD_WORKSPACE_ID
)

message = client.messages.create(
    model="claude-haiku-5-5",
    max_tokens=1024,
    messages=[{"role": "user", "content": "Hello!"}],
)
for block in message.content:
    if block.type == "text":
        print(block.text)
```

`project` may be omitted. If you pass a `credentials=` object that exposes a
project (e.g. a service-account credential's `project_id`), the client uses it.
With ADC, the client fills it in lazily on the first request from the project ADC
resolves to (a service-account keyfile, the `GOOGLE_CLOUD_PROJECT` environment
variable, or instance metadata). If no project can be resolved (plain user ADC,
an explicit `token_provider`, or credentials without a project), the first
request raises an error asking for `project`.
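
The lookup order can be sketched as follows. `resolve_project`, its
`adc_project` callback, and the error it raises are hypothetical.

```python
from types import SimpleNamespace
from typing import Any, Callable, Optional


def resolve_project(
    project: Optional[str] = None,
    *,
    credentials: Optional[Any] = None,
    token_provider: Optional[Callable[[], Any]] = None,
    adc_project: Callable[[], Optional[str]] = lambda: None,
) -> str:
    """Hypothetical helper mirroring the documented project lookup."""
    # `project` stands for the argument or ANTHROPIC_GOOGLE_CLOUD_PROJECT.
    resolved = project
    if not resolved and credentials is not None:
        # Service-account credentials expose project_id; other types may not.
        resolved = getattr(credentials, "project_id", None)
    if not resolved and credentials is None and token_provider is None:
        # ADC is only consulted when no explicit credential source was given.
        resolved = adc_project()
    if not resolved:
        raise ValueError("Could not resolve a project; pass project=")
    return resolved


# Stand-in for a service-account credential object.
fake_credentials = SimpleNamespace(project_id="sa-project")
print(resolve_project(credentials=fake_credentials))  # sa-project
```

`google.auth.default()` returns a `(credentials, project_id)` pair, so a real
`adc_project` callback could be `lambda: google.auth.default()[1]`.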

### Other credential modes

<details>
<summary>Explicit <code>google.auth</code> credentials</summary>

```python
from google.oauth2 import service_account
from anthropic import AnthropicGoogleCloud

credentials = service_account.Credentials.from_service_account_file(
    "service-account.json",
    scopes=["https://www.googleapis.com/auth/cloud-platform"],
)

client = AnthropicGoogleCloud(
    location="us-central1",
    workspace_id="wrkspc_...",
    credentials=credentials,
    # project= is taken from the service account when omitted
)
```

</details>

<details>
<summary>Custom token provider</summary>

Use this when you already have a token-minting layer (a sidecar, a proxy, a
broker) and don't want the SDK to talk to `google.auth` at all:

```python
from anthropic import AnthropicGoogleCloud

client = AnthropicGoogleCloud(
    project="your-gcp-project",
    location="us-central1",
    workspace_id="wrkspc_...",
    token_provider=lambda: my_token_broker.fetch(),  # invoked on every request
)
```

On `AsyncAnthropicGoogleCloud` the provider may also be `async`.
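
Because the provider runs on every request, it is usually worth caching the token
until shortly before it expires. A minimal sketch, assuming your broker returns a
token and its lifetime in seconds; `cached_token_provider`, `fetch_from_broker`,
and the 60-second margin are hypothetical.

```python
import asyncio
import time
from typing import Awaitable, Callable, Optional, Tuple


def cached_token_provider(
    fetch: Callable[[], Awaitable[Tuple[str, float]]],
    margin: float = 60.0,  # assumed safety margin, in seconds
) -> Callable[[], Awaitable[str]]:
    """Hypothetical helper: wrap `fetch` so a token is reused until near expiry."""
    token: Optional[str] = None
    refresh_at = 0.0
    lock = asyncio.Lock()

    async def provider() -> str:
        nonlocal token, refresh_at
        # The lock keeps concurrent requests from refreshing at the same time.
        async with lock:
            if token is None or time.monotonic() >= refresh_at:
                token, lifetime = await fetch()
                refresh_at = time.monotonic() + lifetime - margin
            return token

    return provider


async def fetch_from_broker() -> Tuple[str, float]:
    # Hypothetical stand-in for a call to your token broker.
    return "example-token", 3600.0
```

Pass it as `token_provider=cached_token_provider(fetch_from_broker)`.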

</details>

### Streaming

```python
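from anthropic import AnthropicGoogleCloud

client = AnthropicGoogleCloud(
    project="your-gcp-project", location="us-central1", workspace_id="wrkspc_..."
)

with client.messages.stream(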
    model="claude-haiku-5-5",
    max_tokens=1024,
    messages=[{"role": "user", "content": "Hello!"}],
) as stream:
    for text in stream.text_stream:
        print(text, end="", flush=True)
```

### Async

```python
import asyncio

from anthropic import AsyncAnthropicGoogleCloud

client = AsyncAnthropicGoogleCloud(
    project="your-gcp-project", location="us-central1", workspace_id="wrkspc_..."
)


async def main() -> None:
    # Single request: wait for the complete message.
    message = await client.messages.create(
        model="claude-haiku-5-5",
        max_tokens=1024,
        messages=[{"role": "user", "content": "Hello!"}],
    )
    for block in message.content:
        if block.type == "text":
            print(block.text)

    # Streaming request: print text as it arrives.
    async with client.messages.stream(
        model="claude-haiku-5-5",
        max_tokens=1024,
        messages=[{"role": "user", "content": "Hello!"}],
    ) as stream:
        async for text in stream.text_stream:
            print(text, end="", flush=True)


asyncio.run(main())
```

## Configuration

| Argument | Environment variable | Notes |
|---|---|---|
| `project` | `ANTHROPIC_GOOGLE_CLOUD_PROJECT` | Only needed when the base URL is derived; if omitted, back-filled from Google credentials on the first request. |
| `location` | — | Required only when deriving the base URL. |
| `workspace_id` | `ANTHROPIC_GOOGLE_CLOUD_WORKSPACE_ID` | Required when the base URL is derived, except for organization-level routes. |
| `base_url` | `ANTHROPIC_GOOGLE_CLOUD_BASE_URL` | Overrides the derived gateway URL for every route. |
| `skip_auth` | — | For pre-authenticated proxies: skips token attachment. |
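
These options combine into two common setups: a derived gateway URL, or a
pre-authenticated proxy. A minimal sketch that builds the constructor arguments
for each; `client_options`, the proxy URL, and the placeholder values are
hypothetical.

```python
from typing import Any, Dict, Optional


def client_options(proxy_url: Optional[str] = None) -> Dict[str, Any]:
    """Hypothetical helper: constructor arguments for either setup."""
    if proxy_url is not None:
        # The URL is not derived, so project, location, and workspace_id are not
        # required. The proxy is assumed to attach credentials itself.
        return {"base_url": proxy_url, "skip_auth": True}
    # Derived URL: authenticate with ADC. All values here are placeholders.
    return {
        "project": "your-gcp-project",
        "location": "us-central1",
        "workspace_id": "wrkspc_...",
    }


# Hypothetical proxy address.
print(client_options("http://localhost:8080"))
```

Either result can be passed as `AnthropicGoogleCloud(**client_options(...))`. If
the proxy forwards requests but does not add credentials, set `base_url` alone
and leave `skip_auth` unset so the client still attaches a token.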
